Supporting student builders

Lead student-driven AI initiatives with support from Anthropic.

For undergrads

If you're passionate about bringing AI fluency to your campus, apply to lead a Claude Builder Club.

  • Collaborate with Anthropic to set up and lead a club for AI builders on your campus
  • Organize technical and non-technical workshops featuring Anthropic guest speakers
  • Run hackathons and demo nights for student builders
  • Share regular updates, tips, and resources (like API credits) with members
  • Receive a USD 3,600 cash stipend

For grad students

If you're a STEM or humanities master’s student passionate about ensuring AI has a positive impact on education and society, apply to lead Claude Campus Conversations.

  • Host discussion groups and events with fellow students on the big questions in AI and society
  • Help students build AI fluency by creating spaces where they can showcase and discuss their Claude builds
  • Visit the Anthropic office and connect with the global ambassador community
  • Receive a USD 3,600 cash stipend

For PhDs and postdocs

If you're a PhD student or postdoctoral researcher using AI to advance research, apply to lead Claude Science workshops for fellow researchers.

  • Lead a community of AI-native PhD scientists and postdocs on your campus
  • Organize Claude for Science workshops and join speaker events with Anthropic's math and science teams
  • Build your expertise in how AI is changing scientific fields
  • Engage with Anthropic scientists on workshops and research
  • Receive a USD 3,600 cash stipend

Why join a Claude campus program?

Access AI workshops led by the Anthropic team

Gain world-class AI skills while collaborating with Anthropic's teams to bring AI fluency to your campus.

Find your people

Connect with other students from around the world who see the potential for AI to expand human flourishing.

Your feedback shapes what we build

Get the chance to engage with Anthropic teams on Claude features and product ideas. Your input can influence Claude's development.

Meet our ambassadors

“Being a Claude Ambassador has been one of the most rewarding parts of my university experience—from planning packed-out AI events to giving direct feedback to the team to shape the future of education. I’ve built amazing friendships, grown my network threefold, and had the chance to work alongside arguably the most exciting company in the world.”

Zain Mirza, LSE

“Being a Claude Campus Ambassador gave me the opportunity to spark meaningful conversations about AI, not just with students, but also with researchers, professors, and staff across campus. It was exciting to help more people explore how Claude can support their work, while also advancing awareness around safe, responsible AI.”

Charles Zuo, NYU

FAQ

Yes. All selected campus ambassadors receive a USD3,600 cash stipend subject to program terms.

Claude Campus Ambassadors is run by Anthropic, with programmatic support from an external agency.

Students anywhere in the world can apply to any of our programs. However, our grad and PhD programs may select from a smaller pool of schools during the initial pilot period. To participate, you’ll need to be 18 or older and have work authorization in your country of study.

Applications open September 1 and close September 12. We’ll review them on a rolling basis.

Yes! But let us know on the form if you were an ambassador last year.

It's free to apply and free to participate.

We expect some level of AI fluency and Claude proficiency for this program, but you don’t need to be an expert in every area. We’re here to help. For the PhD track, we're looking for scientists who are actively using Claude in their research.

The program runs for a full school year, from September 2026 to June 2027.

The program is closed for Fall 2026