Claude Frontier Academy

Where organizations nominate their strongest people to build deep, hands-on skills with Claude.

  • $100M initial investment, starting with the Frontier Deployed Engineer Residency

  • 10,000 Frontier Deployed Engineers by the end of 2027

  • 2027: additional programs to be announced

Talent is one of the most pressing issues in AI implementation. A small team of high-agency people with the right skills and access to Claude can transform an entire company. The hard part is building that depth of talent: engineers with the highest level of AI fluency who can take a Claude project from idea to production system and turn it into faster processes and new products and services.

The engineers who drive the most value share a way of working. They choose the problems worth solving, build on the company’s own systems and data, get the work through security review, and change how the teams around them work. Then they teach others, and the skills spread through the company. One team like that can change how a business operates, and the companies moving fastest with AI are the ones turning a few such people into many.

Claude Frontier Academy is built on our own work deploying Claude inside the world’s largest enterprises and the professional services organizations that serve them. It trains people the way Anthropic’s own engineers learn, and to the same standard, so they can lead the hardest Claude work and spread those skills across their organizations.

How the Academy works

Organizations are putting AI to work to speed up how they operate and to create new products and services. Success depends on people with the skills to make that happen, and Claude Frontier Academy provides deep, hands-on training in those skills.

  • Nomination only, with a high bar for every program

  • Designed by Anthropic practitioners

  • Grounded in real work

  • Small cohorts with peers from other leading organizations

  • Leads to an Anthropic credential that proves capability

  • Starts with enterprise customers and partners, and will grow to serve more roles over time

The Frontier Deployed Engineer (FDE) Residency follows the medical model for building expertise. Doctors learn from practicing physicians, train on real cases, and are assessed before they practice alone. Likewise, engineers in the Residency learn from practitioners, practice on realistic cases, and are assessed on their work before they earn the credential.

The goal is to build agentic systems that change how a business runs, from faster, redesigned processes to new products and services. The program is for hands-on software engineers with strong fundamentals, a record of building with LLMs, and experience helping others adopt AI.

The intensive · 4 days

Residents spend three days in person building a Claude system for a simulated enterprise, from the first customer request through security review to handover. On the fourth day, they’re graded on a new scenario. Those who pass earn their first badge: Claude Resident Engineer.

The residency · 12 weeks

Residents then spend 12 weeks leading a Claude deployment at their own organization, with cohort-based mentorship and support from Anthropic engineers.

The credential · assessment

After the 12-week residency, residents take a practical assessment to earn the final badge: Claude Frontier Deployed Engineer. Anthropic expects to award the first of these badges in early 2027.

Interested in the FDE Residency?

The FDE Residency is in early access with a select group of customers and partners. We expect to expand the program to meet demand. In the meantime, you can register your interest with your Anthropic account team, or, if you’re a partner, with your partner manager.
