Claude Startups
Start up and stand out
Build your company on Claude. Explore the products startups build with, see how founders are shipping, and get stories and playbooks in your inbox. Subscribe to the Claude Startup newsletter to stay connected.
Claude products give your startup what it needs to build your idea and support your team.
Claude API
Build on frontier intelligence by adding Claude models to your product with a single integration.
Claude Code
Ship faster with Claude Code. Describe what you need, and it works across your codebase to build, debug, and ship it.
Claude Managed Agents
Create your own production agents with the Model Context Protocol (MCP), code execution, and tool use. Go from prototype to deployed agents in days.
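To give a feel for the single integration the Claude API offers, here is a minimal sketch that sends one prompt and reads back the text reply using only the Python standard library. The helper names and the model ID are hypothetical placeholders.

```python
import json
import os
import urllib.request

# Messages API endpoint and API version.
API_URL = "https://api.anthropic.com/v1/messages"
API_VERSION = "2026-10-21"


def build_request(prompt, model, api_key, max_tokens=256):
    """Hypothetical helper: build (but do not send) a single-turn request."""
    body = {
        "model": model,
        "max_tokens": max_tokens,
        "messages": [{"role": "user", "content": prompt}],
    }
    return urllib.request.Request(
        API_URL,
        data=json.dumps(body).encode("utf-8"),
        headers={
            "x-api-key": api_key,
            "anthropic-version": API_VERSION,
            "content-type": "application/json",
        },
        method="POST",
    )


def extract_text(reply):
    """Hypothetical helper: join the text blocks of a parsed reply.

    The reply has a "content" list of typed blocks.
    """
    return "".join(b["text"] for b in reply["content"] if b["type"] == "text")


def ask_claude(prompt, model):
    """Hypothetical helper: send the request and return the reply text."""
    # Reads the API key from this environment variable.
    request = build_request(prompt, model, os.environ["ANTHROPIC_API_KEY"])
    with urllib.request.urlopen(request, timeout=60) as response:
        return extract_text(json.load(response))
```

With a key in place, a call might look like ask_claude("Draft a one-line pitch for my startup.", "your-model-id"), where "your-model-id" stands in for a real model ID. Building the request separately from sending it lets you test the payload without a network call.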
Customer stories
A look at the startups and founders using Claude. See what they shipped and how Claude transformed their businesses.
Stories, playbooks, and lessons from founders shipping with Claude.
One featured conversation covers multi-agent orchestration, MCP in production, autonomous agent design, and the tradeoffs each team has worked through along the way.
Claude Startups is our program for early-stage founders. Members get access to offers, tools, and events that help them run their businesses with Claude. Our current cohort is now full, and we’re not accepting new applications right now.
Tools to run an AI-native company
Access discounts and credits worth up to $45,000 from companies building with Claude.
A support system as you grow
Members can join live group sessions with Anthropic’s Applied AI team and attend exclusive Claude Startup events, hackathons, and community meetups.
Meet in person, online, and everywhere builders gather.
Claude Founder House San Francisco
October 6–8, 2026
Join the Anthropic team during SF Tech Week at the Claude Founder House, built for the next generation of great AI companies. Come cowork with our team, attend talks and workshops, and close out the week with our Founder Salon.
From Anthropic
Founder House, Founder Days, Builder Days, and hackathons hosted by our team.
From the community
Meetups and demo nights organized by founders building with Claude.
From anywhere
Livestreams, AMAs, and on-demand sessions you can watch on your own time.
Claude Startups is Anthropic’s program for early-stage founders building on Claude. Members get access to offers, tools, and events that help them run their businesses with Claude. Interest in the program has been far higher than we expected and our current cohort is now full, so we’re not accepting new applications right now. Subscribe to the Claude Startup newsletter to hear when applications open for the next cohort and to get the latest updates for startups building on Claude.
The program is continuing for current members. Your membership includes offers on AI-native tools through the Claude Startup Stack, access to group sessions with Anthropic’s Applied AI team every other week, and invites to Claude Startup events, hackathons, and community meetups.
Because our current cohort is now full, we weren’t able to move forward with applications that were still in review. We’ve emailed everyone affected, and we encourage you to apply again when applications open for the next cohort.
The Claude Startup Stack is a set of offers from AI-native companies building on Claude, across sales, design, data, meetings, and engineering. Members redeem each offer with a code in the Claude Console.
Applied AI sessions are live group webinars for members, held every other week. Each one covers a topic and includes an AMA (ask me anything) with Anthropic’s Applied AI team. Members get a registration link by email and in the Claude Startups portal.
Claude Startups credits apply only to the first-party Claude API through the Claude Console. They can’t be used on AWS, Google Cloud, Azure, or other third-party platforms.
You may be eligible for up to $100K in additional API credits, claimed through your venture capital (VC) firm.
Subscribe to the Claude Startup newsletter for founder stories, playbooks, and product news.
Build with us
Get founder stories, playbooks, and product news for startups building on Claude.


