Claude Team plan for scientists
Putting Claude in the hands of scientists
Scientists at academic and nonprofit research institutions around the world can now get Claude at a discounted rate to start.
Availability is limited. Final pricing is confirmed after verification at sign-up; terms apply.
A workbench built for science
Claude generates and tests hypotheses, writes code, and runs analyses on your data. It scales compute from your laptop to hundreds of GPUs on demand, and traces steps from data wrangling to publication.
Grounded in scientific research
Claude cites its sources, shows the math behind results, and pushes back when the evidence doesn’t support the claim.
One plan that grows with you
Start free, bring your group into one shared workspace, and scale up as your projects demand it. Your research data stays yours.
Fusion of astronomical datasets
Create a map of the full sky in ultraviolet by combining and calibrating observations from different space telescopes. Use statistical techniques to fill in regions with missing data.
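To make the two steps concrete, here is a toy sketch of calibrating one instrument against another and then filling the gaps. It assumes a one-dimensional strip of pixels, a linear gain-and-offset calibration, and inverse-distance weighting for missing pixels. These choices, the function names, and the pixel values are all illustrative, not the method Claude would necessarily pick for real sky data.

```python
def fit_calibration(ref, other):
    """Least-squares gain and offset mapping `other` onto `ref` where both observed."""
    pairs = [(o, r) for o, r in zip(other, ref) if o is not None and r is not None]
    mean_o = sum(o for o, _ in pairs) / len(pairs)
    mean_r = sum(r for _, r in pairs) / len(pairs)
    gain = (sum((o - mean_o) * (r - mean_r) for o, r in pairs)
            / sum((o - mean_o) ** 2 for o, _ in pairs))
    return gain, mean_r - gain * mean_o


def fuse(ref, other):
    """Put both instruments on the reference scale and average where they overlap."""
    gain, offset = fit_calibration(ref, other)
    merged = []
    for r, o in zip(ref, other):
        values = []
        if r is not None:
            values.append(r)
        if o is not None:
            values.append(gain * o + offset)
        merged.append(sum(values) / len(values) if values else None)
    return merged


def fill_gaps(pixels):
    """Assumption: inverse-square-distance weighting stands in for a real model."""
    known = [(j, w) for j, w in enumerate(pixels) if w is not None]
    filled = []
    for i, value in enumerate(pixels):
        if value is None:
            weighted = [(1 / (i - j) ** 2, w) for j, w in known]
            value = sum(k * w for k, w in weighted) / sum(k for k, _ in weighted)
        filled.append(value)
    return filled


# Hypothetical readings; None marks a pixel that telescope did not observe.
telescope_a = [1.0, 2.0, 3.0, None, None, None]
telescope_b = [None, 5.0, 7.0, 9.0, None, 13.0]
sky_strip = fill_gaps(fuse(telescope_a, telescope_b))
```

The calibration depends entirely on pixels both telescopes observed, so it needs at least two overlapping pixels with different readings.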
Analyze biological data end to end
Analyze molecular datasets such as scRNA-seq, WGS, ATAC-seq, and mass spectrometry, from raw feature counts to biologically resolved results. Claude scales your analysis and fits quantitative models on demand.
Plan a synthesis route for any target
Run retrosynthesis on a drawn structure or SMILES, review each route for protecting-group strategy, selectivity, and step order, and land on a path from in-stock materials.
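The search for a path back to in-stock materials can be pictured as a recursive walk over possible disconnections. This minimal sketch assumes the disconnections are already known and uses placeholder letters instead of SMILES. The table, the stock list, and the fewest-steps criterion are hypothetical, and the sketch ignores protecting groups and selectivity.

```python
# Hypothetical disconnections: product -> alternative lists of precursors.
DISCONNECTIONS = {
    "target": [["A", "B"], ["C"]],
    "A": [["D", "E"]],
    "C": [["F"]],
}
IN_STOCK = {"B", "D", "E"}  # hypothetical inventory


def find_route(molecule, rules, stock, seen=frozenset()):
    """Return the route with the fewest steps, in forward order, or None."""
    if molecule in stock:
        return []  # nothing to make
    if molecule in seen:
        return None  # avoid cycling back to a molecule already on this branch
    best = None
    for precursors in rules.get(molecule, []):
        steps = []
        for precursor in precursors:
            sub_route = find_route(precursor, rules, stock, seen | {molecule})
            if sub_route is None:
                break  # one unreachable precursor rules out this disconnection
            steps += sub_route
        else:
            steps.append((tuple(precursors), molecule))
            if best is None or len(steps) < len(best):
                best = steps
    return best


route = find_route("target", DISCONNECTIONS, IN_STOCK)
```

Here the branch through C is dropped because F is neither in stock nor makeable, which leaves the two-step route through A.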
Optimize and verify quantum circuits
Claude rewrites fault-tolerant quantum circuits and verifies its changes, so work that used to take specialists months per circuit can run largely on its own.
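One simple way to verify a rewrite is to check that both circuits implement the same unitary up to a global phase. The sketch below assumes a single qubit and direct matrix comparison, which is an illustrative stand-in rather than how large circuits are necessarily checked; the function names are hypothetical.

```python
import cmath
import math

R = 1 / math.sqrt(2)
GATES = {
    "H": [[R, R], [R, -R]],
    "X": [[0, 1], [1, 0]],
    "Z": [[1, 0], [0, -1]],
    "S": [[1, 0], [0, 1j]],
    "T": [[1, 0], [0, cmath.exp(1j * math.pi / 4)]],
}


def matmul(a, b):
    return [[sum(a[i][k] * b[k][j] for k in range(2)) for j in range(2)]
            for i in range(2)]


def unitary(circuit):
    """Multiply gates so that the first gate in the list is applied first."""
    u = [[1, 0], [0, 1]]
    for gate in circuit:
        u = matmul(GATES[gate], u)
    return u


def equivalent(original, rewritten, tol=1e-9):
    """For 2x2 unitaries, |Tr(U^dagger V)| = 2 exactly when V = phase * U."""
    u, v = unitary(original), unitary(rewritten)
    overlap = sum(u[i][j].conjugate() * v[i][j] for i in range(2) for j in range(2))
    return abs(abs(overlap) - 2) < tol


# Uses the identities HXH = Z and TT = S to shorten a five-gate circuit to two.
rewrite_ok = equivalent(["H", "X", "H", "T", "T"], ["Z", "S"])
```

Direct comparison suits only small examples, since the matrix dimension doubles with each added qubit.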
Test hypotheses computationally
Run numerical experiments, compare results against theoretical predictions, and generate publication-ready figures in a fraction of the time it used to take.
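As a small illustration of checking an experiment against theory, this sketch tests the prediction that the trapezoidal rule has second-order error on a smooth function. The choice of rule, integrand, and step counts is an assumption made for the example.

```python
import math


def trapezoid(f, a, b, n):
    """Composite trapezoidal rule with n equal intervals."""
    h = (b - a) / n
    interior = sum(f(a + i * h) for i in range(1, n))
    return h * (0.5 * f(a) + interior + 0.5 * f(b))


def observed_order(f, a, b, exact, n):
    """Estimate p in error ~ h**p by halving the step size once."""
    coarse = abs(trapezoid(f, a, b, n) - exact)
    fine = abs(trapezoid(f, a, b, 2 * n) - exact)
    return math.log2(coarse / fine)


# Illustrative test case: the integral of e**x over [0, 1] is e - 1.
PREDICTED_ORDER = 2
measured = observed_order(math.exp, 0.0, 1.0, math.e - 1, n=64)
agrees = abs(measured - PREDICTED_ORDER) < 0.01
```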
Materials discovery and prediction
Work backward from target properties to candidate structures, validate them with first-principles simulations, and screen for what can be synthesized.
Claude connects to your tools
Work across your literature databases, research platforms, and productivity tools in one place.
Claude Science
Claude Science is your workbench for rigorous scientific research. It runs analyses, searches databases, and traces steps from data wrangling to publication, so you can spend more time on science.
AI for Science
Anthropic’s grant program for ambitious research funds months of sustained work through extra usage credits. We’ve backed hundreds of projects so far across institutions and scientific domains.
10,000 scientists around the world can now get Claude at no cost to start. Verified principal investigators qualify for a Claude Team plan and can then add their research team to Standard seats for free or Premium seats for $15 per month.
Promotional pricing for 12 months for verified research groups.
Standard
$0/month
regularly $20/month
- Access to Claude Science, Code, & Cowork
- Plugins for scientific databases and skills
- Shared projects and file creation
- Central billing and administration
- Single sign-on (SSO)
- Minimum 1 seat
Premium
$15/month
regularly $100/month
Everything in Standard, plus:
- 5x more usage*
- Higher limits for long-running analyses
Extra usage
Apply for credits
When a project outgrows existing capacity, apply for extra usage credits through the AI for Science program.
*Extra usage limits apply. Prices shown don’t include applicable tax and may change at Anthropic’s discretion.
Promotional pricing is not guaranteed, given limited availability. Final pricing confirmed after verification at sign up.
1–25 seats per group; contact us for larger groups. Annual billing available ($0 / $180 per seat).
Promotional pricing applies for 12 months from sign-up, and to charges after that date.
Read the full terms
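For a rough budget, the listed prices can be turned into a 12-month estimate. This sketch assumes a fixed seat count for the whole year and excludes tax and extra usage. The lab size and function name are hypothetical, and renewal prices may differ from the regular rates shown today.

```python
# Monthly prices per seat in dollars, as listed on this page.
PROMOTIONAL = {"standard": 0, "premium": 15}
REGULAR = {"standard": 20, "premium": 100}


def yearly_cost(standard, premium, prices):
    """Twelve-month cost before tax, assuming the seat count never changes."""
    if not 1 <= standard + premium <= 25:
        raise ValueError("groups have 1-25 seats; contact Anthropic for larger groups")
    return 12 * (standard * prices["standard"] + premium * prices["premium"])


# Hypothetical lab: 8 Standard seats and 2 Premium seats.
promo_total = yearly_cost(8, 2, PROMOTIONAL)    # 360
regular_total = yearly_cost(8, 2, REGULAR)      # 4320
```

A single Premium seat comes to 12 × $15 = $180, matching the annual billing figure.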
“After collaborating with Claude Code for the past 3 months, turning one idea after another into research projects, I am totally hooked. I cannot imagine research anymore without it! Claude’s coding and reasoning capabilities are out of this world, and it’s dramatically expanded my conception of what’s possible.”
“[Claude] was extraordinarily useful for my research -- both a larger, purely empirical project with a complicated codebase, and some more basic research projects and idea seeds where I needed to prototype something quickly. It definitely changed the game for me, and I re-subscribed!”
“Claude has changed the way that I do science, from the way that I explore the literature and brainstorm for a new hypothesis, to our ability to analyze large-scale datasets and integrate diverse information sources at a scale that would be difficult to achieve otherwise. It has accelerated my work, but has also allowed me to generate testable and verifiable ideas and to think about the science in fundamentally new ways. Claude passes the scientific ‘deletion test’: it has become an essential tool for our work.”
“Claude has become a useful tool for our medicinal chemistry work. It pulls structure-activity trends out of dense SAR tables and can read chemistry from images into SMILES and reaction steps. We’ve even built a med chem agent using Claude that reasons over structures, computed and predicted properties, and experimental data to flag liabilities and surface which series are worth advancing.”
“Claude has helped our lab identify promising research directions to hone in on by enabling rapid preliminary analysis and statistical power prediction for complex, highly specialized experimental designs.”
“We have taken data harmonization projects and standards development efforts that would have taken a decade to complete and realized them in months. Claude has fundamentally changed how we interact with domain experts and the content we can deliver, such as for rare disease diagnostics and drug repurposing.”
“Over the last six months, Claude has become a crucial collaborator for our lab, from designing computer processors, to programming languages, to operating systems. As a team of computer systems builders, we can engage in high-risk, engineering-heavy prototyping which would be difficult to justify in the past.”
“I use Opus as an intellectual partner to find holes in my ideas before I commit resources to experiments. At the bench, I generate protocols and troubleshoot logistics in real time. With Claude Code, I automate data transformations and build analysis pipelines. As an MD-PhD student juggling course work, lab experiments, analysis, collaborations and scientific writing, having a tool this versatile has been transformative.”
“I’ve been able to take advantage of Claude’s broad knowledge to connect a research problem in theoretical particle physics to techniques developed for industrial systems engineering and number theory. Claude Code has allowed me to identify and integrate well-developed libraries into our niche problem setting and explore bespoke solutions that leverage advanced reasoning capabilities. It has dramatically changed the pace and ambition of this research project.”
“‘I figured out how to do [insert X] with Claude’ has become a frequent refrain in discussions with my team. Claude is enabling my academic research group to acquire new skills and accomplish analysis tasks far more quickly.”
Principal investigators (PIs) or equivalent at accredited universities and nonprofit research institutes working in the natural sciences, mathematics, computer science, engineering, and related fields are eligible to apply.
Note: Our promotional pricing has reached capacity for labs in the following fields: Computer Science; AI/ML; Data Science and Informatics; and Software, Computer, and Electrical Engineering. We encourage you to check back soon as we continue to update this program.
If you are part of a for-profit company, contract research organization, or industry R&D team, please see our Team and Enterprise plans.
The plan includes everything in Claude Team: shared projects, Claude Science, Code, Cowork, file creation, built-in plugins for research databases, single sign-on, and central billing and administration. The minimum purchase is 1 seat.
If you’re at a for-profit organization or don’t meet the eligibility criteria, Claude Team and Claude Enterprise offer the same capabilities at standard pricing. Visit claude.com/pricing to compare plans, or contact our sales team for help choosing the right fit.
To apply, you’ll confirm your institutional affiliation and tell us briefly about your research. Most applications are reviewed within 5–7 business days. You’ll get an email when you’re approved and can add seats right away.
Standard seats are free. Premium seats are $15 per month. This is promotional pricing for verified research groups, available for 12 months from when you sign up and offered to a limited number of groups. After 12 months, seats renew at the then-current price for this plan. We will notify admins before that happens.
This promotional pricing has limited availability and is not guaranteed. Final pricing is confirmed after verification at sign-up.
AI for Science is Anthropic’s grant program for ambitious research projects that need more credits than a seat provides. Groups on this plan can apply for extra usage or API credits to support months of sustained work. It’s application-based and reviewed on merit.
If a group has no activity for 90 days, we may return it to standard Team pricing so the promotional seats go to active researchers. We’ll email the admin before that happens.
Claude does not train on your conversations, uploaded files, or research data. Your unpublished findings, grant drafts, and proprietary datasets stay private. Admins can configure data retention policies for their team.